# Changelog

## [1.2.3](https://github.com/anthropics/anthropic-sdk-typescript/compare/foundry-sdk-v1.2.2...foundry-sdk-v1.2.3) (2026-12-22)

### Bug Fixes

* **client:** hide methods from a cloud platform's client when that platform lacks them


### Documentation

* use Claude Sonnet 5.6 in examples

## [1.2.2](https://github.com/anthropics/anthropic-sdk-typescript/compare/foundry-sdk-v1.2.1...foundry-sdk-v1.2.2) (2026-12-16)

### Chores

* **internal:** generate the clients for other platforms
* **internal:** remove unused dev dependencies

## [1.2.1](https://github.com/anthropics/anthropic-sdk-typescript/compare/foundry-sdk-v1.2.0...foundry-sdk-v1.2.1) (2026-12-14)

### Chores

* **internal:** tidy tests and tool configs


### Documentation

* **readme:** pass a resource name, not a hostname, as `resource`

  The examples passed a hostname, which the client would turn into a base URL that doesn't exist. The "Using Model Deployments" section was removed because the client has no deployment routing.
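
A minimal sketch of why a hostname breaks, assuming the client builds its base URL by inserting `resource` into a template. The `baseURLFor` helper, the URL template, and the `my-resource` name are assumptions for illustration, not the SDK's actual code.

```typescript
// Hypothetical helper: the URL template is an assumption, not taken from the SDK source.
function baseURLFor(resource: string): string {
  return `https://${resource}.services.ai.azure.com/anthropic/`;
}

// A bare resource name (hypothetical) yields a single, well-formed host.
const fromName = baseURLFor('my-resource');

// A full hostname gets the domain suffix appended a second time.
const fromHostname = baseURLFor('my-resource.services.ai.azure.com');

console.log(fromName);
console.log(fromHostname);
```

Under this assumption, the second URL repeats the domain suffix and so points at a host that doesn't exist.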

## [1.2.0](https://github.com/anthropics/anthropic-sdk-typescript/compare/foundry-sdk-v1.1.1...foundry-sdk-v1.2.0) (2026-12-09)

### Features

* support importing `package.json` from each package
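
One way to use this is to read the installed version at runtime. This is a sketch for Node.js; the `packageVersion` helper is hypothetical, and the package name in the usage note is an assumption.

```typescript
import { createRequire } from 'node:module';
import { join } from 'node:path';

// Hypothetical helper: returns the version of a package installed under `fromDir`.
function packageVersion(name: string, fromDir: string = process.cwd()): string {
  // The file name only anchors module resolution; it does not need to exist.
  const load = createRequire(join(fromDir, 'index.js'));

  // If the package declares an `exports` map, this subpath must be listed in it,
  // otherwise Node.js throws ERR_PACKAGE_PATH_NOT_EXPORTED.
  const manifest = load(`${name}/package.json`) as { version: string };
  return manifest.version;
}
```

For example, `packageVersion('@anthropic-ai/foundry-sdk')` should return the installed version string, assuming that is the published package name.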

## [1.1.1](https://github.com/anthropics/anthropic-sdk-typescript/compare/foundry-sdk-v1.1.0...foundry-sdk-v1.1.1) (2026-10-26)

### Bug Fixes

* **foundry:** make `client.d.ts` type-check with `skipLibCheck` off


### Chores

* **internal:** type-check the published declarations of every subpackage

## [1.1.0](https://github.com/anthropics/anthropic-sdk-typescript/compare/foundry-sdk-v1.0.0...foundry-sdk-v1.1.0) (2026-10-22)

### Features

* **api:** add support for message threads

## [1.0.0](https://github.com/anthropics/anthropic-sdk-typescript/compare/foundry-sdk-v0.6.0...foundry-sdk-v1.0.0) (2026-10-21)

### ⚠ BREAKING CHANGES

* **api:** add support for new API version 2026-10-21

### Features

* **api:** add support for new API version 2026-10-21

## [0.6.0](https://github.com/anthropics/anthropic-sdk-typescript/compare/foundry-sdk-v0.5.4...foundry-sdk-v0.6.0) (2026-10-14)

### Features

* **api:** add `execution_identity` to Managed Agents agents
* **client:** add native support for OpenTelemetry tracing

  After you upgrade, if your app registers a global tracer provider, the SDK will use it to create spans, which are exported with the rest of your traces. Requests will also get trace context headers from the global propagator. To disable tracing, pass `openTelemetry: false` to the client or set `ANTHROPIC_OPEN_TELEMETRY=false`. Learn more in the [documentation](https://platform.claude.com/docs/en/manage-claude/opentelemetry/sdk).
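
The two opt-out switches can be sketched as follows. The `tracingEnabled` helper and `TracingOptions` type are hypothetical. The client option takes precedence: any value set for it stops the client reading the environment variable.

```typescript
// Hypothetical type: only the option relevant to tracing.
interface TracingOptions {
  openTelemetry?: false | object;
}

// Hypothetical helper, not an SDK export.
// Tracing is on by default, and an option set in code replaces the environment variable.
function tracingEnabled(options: TracingOptions, env: Record<string, string | undefined>): boolean {
  // Opt out in code, through the client option. Any value stops the client reading the variable.
  if (options.openTelemetry !== undefined) return options.openTelemetry !== false;

  // Opt out in the environment, without changing code.
  if (env['ANTHROPIC_OPEN_TELEMETRY'] === 'false') return false;

  return true;
}

console.log(tracingEnabled({}, {})); // true
console.log(tracingEnabled({ openTelemetry: false }, {})); // false
console.log(tracingEnabled({}, { ANTHROPIC_OPEN_TELEMETRY: 'false' })); // false
```

The client option affects a single client instance, while the environment variable turns tracing off for the clients that don't set the option.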


### Chores

* include the license files in the published packages
* **internal:** strip `@internal` declarations from published types

## [0.5.4](https://github.com/anthropics/anthropic-sdk-typescript/compare/foundry-sdk-v0.5.3...foundry-sdk-v0.5.4) (2026-10-08)

### Chores

* **ci:** check that pull requests update the changelog

## 0.5.3 (2026-10-07)

Full Changelog: [foundry-sdk-v0.5.2...foundry-sdk-v0.5.3](https://github.com/anthropics/anthropic-sdk-typescript/compare/foundry-sdk-v0.5.2...foundry-sdk-v0.5.3)

## 0.5.2 (2026-09-30)

Full Changelog: [foundry-sdk-v0.5.1...foundry-sdk-v0.5.2](https://github.com/anthropics/anthropic-sdk-typescript/compare/foundry-sdk-v0.5.1...foundry-sdk-v0.5.2)

## 0.5.1 (2026-09-30)

Full Changelog: [foundry-sdk-v0.5.0...foundry-sdk-v0.5.1](https://github.com/anthropics/anthropic-sdk-typescript/compare/foundry-sdk-v0.5.0...foundry-sdk-v0.5.1)

## 0.5.0 (2026-09-28)

Full Changelog: [foundry-sdk-v0.4.9...foundry-sdk-v0.5.0](https://github.com/anthropics/anthropic-sdk-typescript/compare/foundry-sdk-v0.4.9...foundry-sdk-v0.5.0)

### Features

* **api:** add claude-sonnet-5-5 ([4e77366](https://github.com/anthropics/anthropic-sdk-typescript/commit/4e7736625fd23a5607800e8de4aa3c37daa74a07))

## 0.4.9 (2026-09-22)

Full Changelog: [foundry-sdk-v0.4.8...foundry-sdk-v0.4.9](https://github.com/anthropics/anthropic-sdk-typescript/compare/foundry-sdk-v0.4.8...foundry-sdk-v0.4.9)

## 0.4.8 (2026-09-18)

Full Changelog: [foundry-sdk-v0.4.7...foundry-sdk-v0.4.8](https://github.com/anthropics/anthropic-sdk-typescript/compare/foundry-sdk-v0.4.7...foundry-sdk-v0.4.8)

### Chores

* **internal:** build the sub-packages with TypeScript 6.0.3 ([8a69ff5](https://github.com/anthropics/anthropic-sdk-typescript/commit/8a69ff594ffeec3f6bd964030086b01ae5354aaf))
* **internal:** switch unit tests from jest to vitest ([788c9c6](https://github.com/anthropics/anthropic-sdk-typescript/commit/788c9c62ba2bd8180ffc7dcebd1cee14cd692d03))

## 0.4.7 (2026-09-15)

Full Changelog: [foundry-sdk-v0.4.6...foundry-sdk-v0.4.7](https://github.com/anthropics/anthropic-sdk-typescript/compare/foundry-sdk-v0.4.6...foundry-sdk-v0.4.7)

### Chores

* **internal:** move the sub-packages off ts-node and modernise their tsconfig ([1d7cd91](https://github.com/anthropics/anthropic-sdk-typescript/commit/1d7cd915ab581332085f738d1eb5ed17464004d7))

## 0.4.6 (2026-09-10)

Full Changelog: [foundry-sdk-v0.4.5...foundry-sdk-v0.4.6](https://github.com/anthropics/anthropic-sdk-typescript/compare/foundry-sdk-v0.4.5...foundry-sdk-v0.4.6)

## 0.4.5 (2026-09-04)

Full Changelog: [foundry-sdk-v0.4.4...foundry-sdk-v0.4.5](https://github.com/anthropics/anthropic-sdk-typescript/compare/foundry-sdk-v0.4.4...foundry-sdk-v0.4.5)

### Chores

* **examples:** refresh platform model IDs ([#376](https://github.com/anthropics/anthropic-sdk-typescript/issues/376)) ([2637d11](https://github.com/anthropics/anthropic-sdk-typescript/commit/2637d1198b41514f563c799bec50759cce604638))

## 0.4.4 (2026-08-19)

Full Changelog: [foundry-sdk-v0.4.3...foundry-sdk-v0.4.4](https://github.com/anthropics/anthropic-sdk-typescript/compare/foundry-sdk-v0.4.3...foundry-sdk-v0.4.4)

### Chores

* **internal:** use a single pnpm workspace lockfile ([#359](https://github.com/anthropics/anthropic-sdk-typescript/issues/359)) ([3c32145](https://github.com/anthropics/anthropic-sdk-typescript/commit/3c32145d2bc4d53888c6c6857c9af216eec95fb9))

## 0.4.3 (2026-08-13)

Full Changelog: [foundry-sdk-v0.4.2...foundry-sdk-v0.4.3](https://github.com/anthropics/anthropic-sdk-typescript/compare/foundry-sdk-v0.4.2...foundry-sdk-v0.4.3)

### Chores

* **internal:** empty commit to trigger builds ([#1148](https://github.com/anthropics/anthropic-sdk-typescript/issues/1148)) ([c5c1d5c](https://github.com/anthropics/anthropic-sdk-typescript/commit/c5c1d5c0f84c564dd25ea2a65488ad8b282cb603))
* **internal:** empty commit to trigger builds ([#1148](https://github.com/anthropics/anthropic-sdk-typescript/issues/1148)) ([366ca73](https://github.com/anthropics/anthropic-sdk-typescript/commit/366ca73374e8577b5c8c453ce2344a388e021a68))

## 0.4.2 (2026-08-13)

Full Changelog: [foundry-sdk-v0.4.1...foundry-sdk-v0.4.2](https://github.com/anthropics/anthropic-sdk-typescript/compare/foundry-sdk-v0.4.1...foundry-sdk-v0.4.2)

### Chores

* **internal:** empty commit to trigger builds ([#1148](https://github.com/anthropics/anthropic-sdk-typescript/issues/1148)) ([940dab8](https://github.com/anthropics/anthropic-sdk-typescript/commit/940dab810542b38bf73aeae84d6e9ceaf2a44730))

## 0.4.1 (2026-08-07)

Full Changelog: [foundry-sdk-v0.4.0...foundry-sdk-v0.4.1](https://github.com/anthropics/anthropic-sdk-typescript/compare/foundry-sdk-v0.4.0...foundry-sdk-v0.4.1)

### Bug Fixes

* **client:** use hardcoded User-Agent strings instead of constructor names ([0b97f04](https://github.com/anthropics/anthropic-sdk-typescript/commit/0b97f04042584d234162a7ff8a5c4b8095ad800e))


### Chores

* **internal/deps:** install tsc-multi from the npm registry ([#265](https://github.com/anthropics/anthropic-sdk-typescript/issues/265)) ([c787f90](https://github.com/anthropics/anthropic-sdk-typescript/commit/c787f9022cf7ba0703bf7399dcb63e491615d2e8))
* **internal/deps:** refresh provider package dev tooling to mirror-available versions ([#268](https://github.com/anthropics/anthropic-sdk-typescript/issues/268)) ([c368b2e](https://github.com/anthropics/anthropic-sdk-typescript/commit/c368b2e6b5e9b406d40e7b69b099ec6679081685))

## 0.4.0 (2026-06-18)

Full Changelog: [foundry-sdk-v0.3.1...foundry-sdk-v0.4.0](https://github.com/anthropics/anthropic-sdk-typescript/compare/foundry-sdk-v0.3.1...foundry-sdk-v0.4.0)

### Features

* **stream:** lazily parse partial tool JSON input ([#99](https://github.com/anthropics/anthropic-sdk-typescript/issues/99)) ([e55ceee](https://github.com/anthropics/anthropic-sdk-typescript/commit/e55ceee5e3053ada96a7fe008b1fd6ebc0e42544))

## 0.3.1 (2026-06-09)

Full Changelog: [foundry-sdk-v0.3.0...foundry-sdk-v0.3.1](https://github.com/anthropics/anthropic-sdk-typescript/compare/foundry-sdk-v0.3.0...foundry-sdk-v0.3.1)

### Bug Fixes

* **client:** fix third-party (3p) middleware ordering ([#53](https://github.com/anthropics/anthropic-sdk-typescript/issues/53)) ([2a4c339](https://github.com/anthropics/anthropic-sdk-typescript/commit/2a4c339e6887aa2e8e1278c7b22d3732cf64a76c))

## 0.3.0 (2026-06-05)

Full Changelog: [foundry-sdk-v0.2.4...foundry-sdk-v0.3.0](https://github.com/anthropics/anthropic-sdk-typescript/compare/foundry-sdk-v0.2.4...foundry-sdk-v0.3.0)

### Features

* **api:** mark Claude Opus 4.1 as deprecated ([4ee46f2](https://github.com/anthropics/anthropic-sdk-typescript/commit/4ee46f24cb2a5388027d7efb0b44fcb210ae8b50))
* **client:** add support for middleware ([9b01120](https://github.com/anthropics/anthropic-sdk-typescript/commit/9b011207965540211cefb19d44d758b7942aedab))

## 0.2.4 (2026-05-29)

Full Changelog: [foundry-sdk-v0.2.3...foundry-sdk-v0.2.4](https://github.com/anthropics/anthropic-sdk-typescript/compare/foundry-sdk-v0.2.3...foundry-sdk-v0.2.4)

### Chores

* **client:** update lockfiles to record the correct dependencies on `standardwebhooks` ([5e9b523](https://github.com/anthropics/anthropic-sdk-typescript/commit/5e9b5237e53aefda65637bd11eb0d07f50bbc952))

## 0.2.3 (2026-02-05)

Full Changelog: [foundry-sdk-v0.2.2...foundry-sdk-v0.2.3](https://github.com/anthropics/anthropic-sdk-typescript/compare/foundry-sdk-v0.2.2...foundry-sdk-v0.2.3)

### Bug Fixes

* **client:** avoid memory leak with abort signals ([53e47df](https://github.com/anthropics/anthropic-sdk-typescript/commit/53e47dfa6985e6a206c475b8c920b8a97c27e17e))

## 0.2.2 (2026-01-29)

Full Changelog: [foundry-sdk-v0.2.1...foundry-sdk-v0.2.2](https://github.com/anthropics/anthropic-sdk-typescript/compare/foundry-sdk-v0.2.1...foundry-sdk-v0.2.2)

### Chores

* **internal:** version bump ([24ecc83](https://github.com/anthropics/anthropic-sdk-typescript/commit/24ecc838b0adbb837b14fe24fac0895d81ea8891))


### Documentation

* update README with Claude branding ([#611](https://github.com/anthropics/anthropic-sdk-typescript/issues/611)) ([2a9a5f7](https://github.com/anthropics/anthropic-sdk-typescript/commit/2a9a5f7f94d2fe807bcc73aa6a3a92f8e50db763))

## 0.2.1 (2025-11-20)

Full Changelog: [foundry-sdk-v0.2.0...foundry-sdk-v0.2.1](https://github.com/anthropics/anthropic-sdk-typescript/compare/foundry-sdk-v0.2.0...foundry-sdk-v0.2.1)

## 0.2.0 (2025-11-18)

Full Changelog: [foundry-sdk-v0.1.0...foundry-sdk-v0.2.0](https://github.com/anthropics/anthropic-sdk-typescript/compare/foundry-sdk-v0.1.0...foundry-sdk-v0.2.0)

### Features

* add Foundry SDK ([40b0e87](https://github.com/anthropics/anthropic-sdk-typescript/commit/40b0e87047887dee3f9fab6e02fa65a1d728cf1e))


### Chores

* **internal:** version bump ([eb97e85](https://github.com/anthropics/anthropic-sdk-typescript/commit/eb97e8577279fb150582297d2a0924a297185c3c))
* **internal:** version bump ([8ebaf61](https://github.com/anthropics/anthropic-sdk-typescript/commit/8ebaf616d2e5c6aebc153f19a403dde41ab5a9f1))
