# <img src=".github/logo.svg" alt="" width="32"> Anthropic SDK for Microsoft Foundry

[![NPM version](https://img.shields.io/npm/v/@anthropic-ai/foundry-sdk.svg?color=blue)](https://npmjs.org/package/@anthropic-ai/foundry-sdk)

This library provides access to the Claude API through Microsoft Foundry (Azure AI Foundry). See the [documentation](https://platform.claude.com/docs/en/build-with-claude/claude-in-microsoft-foundry) for more details.

For the direct Claude API at api.anthropic.com, see [`@anthropic-ai/sdk`](https://github.com/anthropics/anthropic-sdk-typescript).

## Installation

```bash
npm install @anthropic-ai/foundry-sdk
```

## Usage

### Basic Usage with API Key

```ts
import { AnthropicFoundry } from '@anthropic-ai/foundry-sdk';

const client = new AnthropicFoundry({
  apiKey: process.env.ANTHROPIC_FOUNDRY_API_KEY, // this is the default and can be omitted
  resource: 'example-resource', // your Foundry resource name
});

const message = await client.messages.create({
  model: 'claude-sonnet-5-6',
  max_tokens: 1024,
  messages: [{ role: 'user', content: 'Hello, Claude!' }],
});

console.log(message.content);
```
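
`message.content` is an array of content blocks rather than a single string. The following is a minimal sketch of one way to pull out only the text. The `ContentBlock` type is a simplified stand-in for the SDK's own types, and `extractText` is a hypothetical helper, not an SDK export.

```ts
// Assumption: simplified stand-in for the SDK's content block types.
type ContentBlock = { type: string; text?: string };

// Hypothetical helper: concatenates the text blocks and skips all other block types.
function extractText(content: ReadonlyArray<ContentBlock>): string {
  return content
    .filter((block) => block.type === 'text')
    .map((block) => block.text ?? '')
    .join('');
}

// Illustrative input, not a real API response.
const sample: ContentBlock[] = [
  { type: 'text', text: 'Hello' },
  { type: 'tool_use' },
  { type: 'text', text: ', world' },
];

console.log(extractText(sample)); // Hello, world
```

With a real response, the call would be `extractText(message.content)`. Filtering on `type` avoids assuming that the first block is always text.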

### Using an Azure AD Token Provider

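To avoid storing a long-lived API key, you can authenticate with Azure AD (Microsoft Entra ID) tokens instead. This example also requires the `@azure/identity` package (`npm install @azure/identity`):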

```ts
import { AnthropicFoundry } from '@anthropic-ai/foundry-sdk';
import { getBearerTokenProvider, DefaultAzureCredential } from '@azure/identity';

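// Tries several credential sources in turn (e.g. environment variables, managed identity, Azure CLI login)
const credential = new DefaultAzureCredential();
const scope = 'https://ai.azure.com/.default';
// Returns an async function that resolves to a bearer token for the given scope
const azureADTokenProvider = getBearerTokenProvider(credential, scope);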

const client = new AnthropicFoundry({
  azureADTokenProvider,
  resource: 'example-resource', // your Foundry resource name
});

const message = await client.messages.create({
  model: 'claude-sonnet-5-6',
  max_tokens: 1024,
  messages: [{ role: 'user', content: 'Hello, Claude!' }],
});

console.log(message.content);
```
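
If the same code runs in environments with and without an API key, you may want to pick the authentication method at startup. The sketch below assumes the client should receive only one credential at a time and that a token provider has the shape `() => Promise<string>`. The `selectAuth` helper and the `TokenProvider` and `AuthOptions` types are hypothetical, not SDK exports.

```ts
// Assumption: a token provider is an async function that resolves to a bearer token.
type TokenProvider = () => Promise<string>;

// Hypothetical type: holds either an API key or a token provider.
type AuthOptions = { apiKey: string } | { azureADTokenProvider: TokenProvider };

// Hypothetical helper: prefers a non-empty API key, otherwise falls back to Azure AD.
function selectAuth(
  env: Record<string, string | undefined>,
  makeProvider: () => TokenProvider,
): AuthOptions {
  const apiKey = env['ANTHROPIC_FOUNDRY_API_KEY'];
  // makeProvider is only called when no API key is available.
  return apiKey ? { apiKey } : { azureADTokenProvider: makeProvider() };
}
```

The result can be spread into the constructor options, for example `new AnthropicFoundry({ ...selectAuth(process.env, () => getBearerTokenProvider(new DefaultAzureCredential(), scope)), resource: 'example-resource' })`. Passing a factory means the Azure credential is not constructed when an API key is present.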
